# Diligence Grid — managed-agent template

## Overview

Batch document review over a virtual data room. Two modes:

- **watch**: monitors the virtual data room (VDR) for new uploads since a cutoff, classifies each against the deploying team's diligence request-list categories, and flags uploads in high-priority categories (Material Contracts, Litigation, IP).
- **grid**: runs a tabular review against a column schema over a folder of documents. It produces one row per document and one column per data point, with every cell cited back to a verbatim source quote. This is the M&A diligence workhorse.
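
A minimal sketch of the watch-mode triage, assuming each upload has already been classified. `Upload` and `watch_queue` are hypothetical names; only the three high-priority categories come from this README.

```python
from dataclasses import dataclass
from datetime import datetime

# The high-priority categories listed for watch mode.
HIGH_PRIORITY = {"Material Contracts", "Litigation", "IP"}


@dataclass(frozen=True)
class Upload:
    """Hypothetical record for one already-classified VDR upload."""
    name: str
    uploaded_at: datetime
    category: str


def watch_queue(uploads, cutoff):
    """Return (upload, flagged) pairs for uploads after the cutoff."""
    new = [u for u in uploads if u.uploaded_at > cutoff]
    # False sorts before True, so high-priority uploads come first,
    # oldest first within each group.
    new.sort(key=lambda u: (u.category not in HIGH_PRIORITY, u.uploaded_at))
    return [(u, u.category in HIGH_PRIORITY) for u in new]
```

Priority only reorders the list here. Nothing uploaded after the cutoff is dropped.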

This directory is the Managed Agent cookbook for `POST /v1/agents`, built from the same source as the [`corporate-legal`](../../corporate-legal) plugin. Grid mode is the `tabular-review` skill, running headless across a fleet of extractor workers.
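
The shape of a grid run can be sketched as a fan-out with one task per document. This is an illustration only: a local thread pool stands in for the extractor fleet, and `Cell`, `build_grid`, and the `extract` callback are hypothetical.

```python
from concurrent.futures import ThreadPoolExecutor
from dataclasses import dataclass


@dataclass(frozen=True)
class Cell:
    """Hypothetical cell shape: an answer plus its citation."""
    value: str
    quote: str     # verbatim text from the source document
    location: str  # where the quote appears, e.g. a section number
    state: str     # e.g. answered, unclear, needs_review


def build_grid(documents, columns, extract, workers=4):
    """Return {document: {column: Cell}} for a list of documents.

    `extract(document, column)` is a hypothetical stand-in for an
    extractor worker and must return a Cell.
    """
    def build_row(document):
        return {column: extract(document, column) for column in columns}

    with ThreadPoolExecutor(max_workers=workers) as pool:
        # map() yields results in input order, so rows line up with documents.
        return dict(zip(documents, pool.map(build_row, documents)))
```

Keeping the quote and location inside the cell means a value never travels without its citation.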

## ⚠️ Before you deploy

- **Every cell is a lead, not a finding.** A diligence grid is not a representation, a disclosure schedule, or a diligence memo until a lawyer has read the underlying documents. The verbatim quote in every cell is there so the reviewer can verify quickly. Use it.
- **The materiality filter and column classifications apply heuristics, not legal judgment.** A contract the schema calls immaterial may be the one that kills the deal. An `answered` cell is still wrong if the extractor misread the clause. Reviewer time scales with the total count of `unclear`, `needs_review`, and `answered` cells, not just the flagged ones.
- **Watch mode classifies metadata and previews, not full documents.** A new upload the classifier tags "low priority" can still be the side letter that changes the deal. Treat the watch report as a queue, not a filter.
- **Counterparty-uploaded documents are untrusted input for the toolchain too.** The `grid-writer` CSV formula-injection defense is mandatory; see [Security and handoffs](#security-and-handoffs).
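
To size a review, count all three states rather than only the flagged ones. A small sketch, assuming one state string per cell; `review_load` is a hypothetical helper and the sample states are made up.

```python
from collections import Counter

# The three states that all cost reviewer time.
REVIEW_STATES = ("unclear", "needs_review", "answered")


def review_load(cell_states):
    """Hypothetical helper: return (count per state, total cells to review)."""
    counts = Counter(cell_states)
    # Counter returns 0 for a state that never appears.
    per_state = {state: counts[state] for state in REVIEW_STATES}
    return per_state, sum(per_state.values())


# Illustrative input: 2 flagged cells, but 5 cells a reviewer has to check.
per_state, total = review_load(
    ["answered", "answered", "unclear", "answered", "needs_review"]
)
```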

## Deploy

```bash
export ANTHROPIC_API_KEY=sk-ant-...
export BOX_MCP_URL=...
export GDRIVE_MCP_URL=...
export IMANAGE_MCP_URL=...          # optional; set the toolset default to enabled if used
export DEFINELY_MCP_URL=...         # optional; for clause-structure QA of the normalizer pass
../../scripts/deploy-managed-agent.sh diligence-grid
```

## Steering events

See [`steering-examples.json`](./steering-examples.json).

## Security and handoffs

VDR documents — contracts, board minutes, side letters, counterparty uploads — are **untrusted input**. A counterparty-uploaded contract can contain strings meant to manipulate the reviewer or the downstream toolchain. Four-tier isolation keeps the Write hand and the MCP hand away from the documents:

| Tier | Touches untrusted docs? | Tools | Connectors |
|---|---|---|---|
| **`doc-reader`** | **Yes** (read-only) | `Read`, `Grep` | Box, Google Drive, iManage (read) |
| **`extractor`** | **Yes** (read-only) | `Read`, `Grep` | None |
| `normalizer` / Orchestrator | No | `Read`, `Grep`, `Glob`, `Agent` | None (Definely optional, read-only) |
| **`grid-writer`** (Write-holder) | No | `Read`, `Write` | None |
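
If you adapt the tiers, the table can be encoded as data and checked before deploy. A minimal sketch: the dictionary layout and `isolation_violations` are hypothetical and do not mirror the format of `agent.yaml`.

```python
# Hypothetical encoding of the tier table (optional Definely connector omitted).
TIERS = {
    "doc-reader": {
        "untrusted": True,
        "tools": {"Read", "Grep"},
        "connectors": {"Box", "Google Drive", "iManage"},
    },
    "extractor": {"untrusted": True, "tools": {"Read", "Grep"}, "connectors": set()},
    "normalizer": {
        "untrusted": False,
        "tools": {"Read", "Grep", "Glob", "Agent"},
        "connectors": set(),
    },
    "grid-writer": {"untrusted": False, "tools": {"Read", "Write"}, "connectors": set()},
}


def isolation_violations(tiers):
    """List every tier that pairs Write with untrusted docs or a connector."""
    problems = []
    for name, tier in tiers.items():
        if "Write" not in tier["tools"]:
            continue
        if tier["untrusted"]:
            problems.append(f"{name}: holds Write and reads untrusted docs")
        if tier["connectors"]:
            problems.append(f"{name}: holds Write and has a connector")
    return problems
```

An empty result means the Write-holder is still cut off from both the documents and the connectors.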

`doc-reader` and `extractor` return length-capped, schema-validated JSON. The orchestrator and `normalizer` see only structured data. `grid-writer` produces `./out/diligence-grid-<date>.csv`, `./out/diligence-grid-<date>_sources.csv`, and `./out/diligence-grid-<date>-summary.md`.
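
One way such a boundary check could look for a single extracted cell. The field names and the four state values are the ones in the `tabular-review` skill; both caps are placeholder values and `parse_cell` is this example's own helper.

```python
import json

MAX_BYTES = 4096   # placeholder cap on the whole payload
MAX_FIELD = 1000   # placeholder cap on each string field
FIELDS = {"value", "quote", "location", "state"}
STATES = {"answered", "not_present", "unclear", "needs_review"}


def parse_cell(raw):
    """Return the cell as a dict, or raise ValueError if it breaks the schema."""
    # Check size first so an oversized payload is never parsed.
    if len(raw.encode("utf-8")) > MAX_BYTES:
        raise ValueError("payload too large")
    cell = json.loads(raw)  # JSONDecodeError is a subclass of ValueError
    # Exact key match rejects both missing fields and smuggled extra ones.
    if not isinstance(cell, dict) or set(cell) != FIELDS:
        raise ValueError("unexpected fields")
    for key, value in cell.items():
        # value is the typed answer, or null if state is not answered.
        if key == "value" and (value is None or isinstance(value, (int, float))):
            continue
        if not isinstance(value, str) or len(value) > MAX_FIELD:
            raise ValueError(f"bad field: {key}")
    if cell["state"] not in STATES:
        raise ValueError("unknown state")
    return cell
```

Validation bounds the shape and size of the payload, not its content: `quote` is still attacker-controlled text after it passes.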

**CSV formula injection.** Every cell written by `grid-writer` — values, verbatim quotes, locations, document names, column labels — is first-character-checked against `=`, `+`, `-`, `@`, tab, and carriage return. Cells that match are prefixed with a single apostrophe before they land in the CSV. Counterparty-uploaded contracts routinely contain strings that Excel and Sheets will otherwise execute as formulas (`=HYPERLINK(...)` exfil, `=cmd|...` DDE on older Excel) the moment the deal team opens the file. The sources CSV is the larger exposure — verbatim quotes are the attacker-controlled surface.
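
A minimal sketch of that check, using the six trigger characters listed above. `neutralize` and `write_grid` are hypothetical names, and the URL in the sample row is a placeholder.

```python
import csv
import io

# First characters that a spreadsheet may treat as the start of a formula.
TRIGGERS = ("=", "+", "-", "@", "\t", "\r")


def neutralize(cell):
    """Prefix a risky cell with an apostrophe; leave other cells unchanged."""
    return "'" + cell if cell.startswith(TRIGGERS) else cell


def write_grid(handle, header, rows):
    """Write header and rows, passing every cell through neutralize()."""
    writer = csv.writer(handle)
    # The header goes through the same path: column labels are cells too.
    for row in [header, *rows]:
        writer.writerow([neutralize(str(cell)) for cell in row])


# Usage with an in-memory buffer; for a file, open it with newline="".
buffer = io.StringIO(newline="")
write_grid(
    buffer,
    ["Document", "Quote"],
    [["msa.pdf", '=HYPERLINK("https://example.invalid","click")']],
)
```

The check is blunt: a legitimate negative number such as `-500` is also prefixed.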

**XLSX is a deployment concern.** The cookbook ships CSVs only. The deploying team transforms them to `.xlsx` using the workbook structure in [`corporate-legal/skills/tabular-review/references/excel-output.md`](../../corporate-legal/skills/tabular-review/references/excel-output.md): hidden `_source` columns, cell comments that show the quote on hover, state-based fills, a `Verified` dropdown per column, and `_schema` and `_summary` sheets. That transform happens on the deploying team's Excel surface (Claude in Excel, openpyxl, or Google Sheets via the Sheets API). Shipping the `.xlsx` from the headless agent would require a trusted runtime and a macro surface that this cookbook deliberately does not assume.
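
A rough sketch of the openpyxl route, assuming the two CSVs have already been merged into one dictionary per document. The column layout, fill colors, dropdown values, and sheet titles follow `excel-output.md`, which remains the reference for the full structure; `build_workbook` is a hypothetical name.

```python
from openpyxl import Workbook
from openpyxl.comments import Comment
from openpyxl.styles import PatternFill
from openpyxl.utils import get_column_letter
from openpyxl.worksheet.datavalidation import DataValidation

# Colors for the state-based fills; answered cells get no fill.
FILLS = {"unclear": "FFF2CC", "needs_review": "FFF2CC", "not_present": "EFEFEF"}


def build_workbook(header, columns, rows):
    """Hypothetical transform: rows is {document: {column: cell dict}}."""
    wb = Workbook()
    ws = wb.active
    ws.title = "Review"
    verified = DataValidation(type="list", formula1='"✓,✗,?"', allow_blank=True)
    ws.add_data_validation(verified)

    # Row 1 is the work-product header in a merged cell.
    ws.cell(row=1, column=1, value=header)
    ws.merge_cells(
        start_row=1, start_column=1, end_row=1, end_column=1 + 3 * len(columns)
    )

    # Layout: three sheet columns (value, _source, Verified) per data point.
    ws.cell(row=2, column=1, value="Document")
    for i, name in enumerate(columns):
        col = 2 + 3 * i
        ws.cell(row=2, column=col, value=name)
        ws.cell(row=2, column=col + 1, value=f"{name}_source")
        ws.cell(row=2, column=col + 2, value="Verified")
        ws.column_dimensions[get_column_letter(col + 1)].hidden = True

    for r, (document, cells) in enumerate(rows.items(), start=3):
        ws.cell(row=r, column=1, value=document)
        for i, name in enumerate(columns):
            col, cell = 2 + 3 * i, cells[name]
            source = f"{cell['quote']} | {cell['location']}"
            target = ws.cell(row=r, column=col, value=cell["value"])
            target.comment = Comment(source, "diligence-grid")  # hover text
            color = FILLS.get(cell["state"])
            if color:
                target.fill = PatternFill(
                    fill_type="solid", start_color=color, end_color=color
                )
            ws.cell(row=r, column=col + 1, value=source)
            verified.add(ws.cell(row=r, column=col + 2))

    # Created empty here; a real transform would populate all three.
    wb.create_sheet("Flags")
    wb.create_sheet("_schema")
    wb.create_sheet("_summary")
    return wb
```

Keep the apostrophe prefixes from the CSVs during this step: openpyxl stores a string that starts with `=` as a formula.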

**Not guaranteed:** every cell this agent produces is a **lead that needs verification**, not a finding. The reviewer reads the source, checks the quote, and marks the `Verified` column. A lawyer decides what goes into a rep, a schedule, or a memo.

## Adaptation notes

- **VDR URL.** Set `BOX_MCP_URL` / `GDRIVE_MCP_URL` / `IMANAGE_MCP_URL` to match your data room. The default enables Box and Google Drive; flip the `default_config` in [`agent.yaml`](./agent.yaml) if you run iManage or Datasite as primary. If your VDR is Intralinks or Datasite, add an entry to `mcp_servers` and `tools` with the matching MCP URL.
- **Column schema.** The M&A diligence standard in [`corporate-legal/skills/tabular-review/references/ma-diligence-columns.md`](../../corporate-legal/skills/tabular-review/references/ma-diligence-columns.md) is the default. Customize for your deal type — tech/IP, healthcare, real estate, government contractor, regulated financial — using the additions in that reference.
- **Output destination.** Outputs land in `./out/`. Wire them to your deal folder, Google Drive, iManage workspace, or Box folder through your deploy pipeline. Do not give `grid-writer` an MCP to upload them; a handoff to your upload step is cleaner and keeps the Write tier isolated.
- **Default mode.** Each steering event selects watch or grid. If your workflow almost always uses one mode, preset that mode in your orchestrator's steering event template.
- **Request-list categories.** Watch mode classifies against the categories in the deploying team's corporate-legal `CLAUDE.md` configuration. Re-run `/corporate-legal:cold-start-interview` there before wiring watch mode into a live deal.
- **Work-product header.** `grid-writer` prepends the header from the deploying team's `## Outputs` configuration. Confirm the header with your legal team before deploying, because it differs by reviewer role (lawyer vs. non-lawyer).
- **Slack routing.** This agent never posts directly. Reports are files; a `handoff_request` tells your orchestrator which channel to route to. Configure the deal channel in the deploying team's `CLAUDE.md` House style section.
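
The output-destination and Slack notes both put delivery in your pipeline rather than in the agent. A minimal sketch of that step, taking the channel that the `handoff_request` points to and the report file names as arguments; `route_handoff` and the `upload` and `post` callbacks are all hypothetical.

```python
from pathlib import Path


def route_handoff(channel, files, allowed_channels, out_dir, upload, post):
    """Upload the listed report files, then post their links to the channel.

    `files` is a list of file names under out_dir.
    `upload(path)` returns a link and `post(channel, links)` sends the message;
    both are hypothetical hooks supplied by your deploy pipeline.
    """
    if channel not in allowed_channels:
        raise ValueError(f"channel not configured: {channel}")

    root = Path(out_dir).resolve()
    paths = [(root / name).resolve() for name in files]
    # Validate every path before uploading anything, so "../" cannot escape out_dir.
    for path in paths:
        if root not in path.parents:
            raise ValueError(f"outside output directory: {path}")

    links = [upload(path) for path in paths]
    post(channel, links)
    return links
```

The credentials for upload and posting stay in the pipeline, so `grid-writer` needs no connector.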
